# MDM Deployment Examples

Example templates for deploying Claude Code [managed settings](https://code.claude.com/docs/en/settings#settings-files) through Jamf, Iru (Kandji), Intune, or Group Policy. Use them as starting points and adjust them to fit your environment.

All templates encode the same minimal example (`permissions.disableBypassPermissionsMode`). See the [settings reference](https://code.claude.com/docs/en/settings#available-settings) for the full list of keys, and [`../settings`](../settings) for more complete example configurations.
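
The dotted name refers to a nested key rather than a literal key containing a dot. Here is a minimal Python sketch of that shape as JSON, assuming the key takes the string value `"disable"` (check the settings reference before relying on it):

```python
import json

# "permissions.disableBypassPermissionsMode" expands to a nested object.
# Assumption: the expected value is the string "disable".
SETTINGS = {"permissions": {"disableBypassPermissionsMode": "disable"}}

# Indented JSON, suitable as the contents of a managed-settings.json file.
managed_settings_json = json.dumps(SETTINGS, indent=2)
print(managed_settings_json)
```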


## Templates

> [!WARNING]
> These examples are community-maintained templates that may be unsupported or incorrect. You are responsible for the correctness of your own deployment configuration.

| File | Use with |
| :--- | :--- |
| [`managed-settings.json`](./managed-settings.json) | Any platform. Deploy to the [system config directory](https://code.claude.com/docs/en/settings#settings-files). |
| [`macos/com.anthropic.claudecode.plist`](./macos/com.anthropic.claudecode.plist) | Jamf or Iru (Kandji) **Custom Settings** payload. Preference domain: `com.anthropic.claudecode`. |
| [`macos/com.anthropic.claudecode.mobileconfig`](./macos/com.anthropic.claudecode.mobileconfig) | Full configuration profile for local testing or MDMs that take a complete profile. |
| [`windows/Set-ClaudeCodePolicy.ps1`](./windows/Set-ClaudeCodePolicy.ps1) | Intune **Platform scripts**. Writes `managed-settings.json` to `C:\Program Files\ClaudeCode\`. |
| [`windows/ClaudeCode.admx`](./windows/ClaudeCode.admx) + [`windows/en-US/ClaudeCode.adml`](./windows/en-US/ClaudeCode.adml) | Group Policy or Intune **Import ADMX**. Writes `HKLM\SOFTWARE\Policies\ClaudeCode\Settings` (REG_SZ, single-line JSON). |
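
If you deploy to both macOS and Windows, one way to keep the formats in sync is to render them from a single source. This sketch produces the plist XML and the single-line JSON for the registry value. It assumes the plist mirrors the JSON structure as nested dictionaries and that the key takes the value `"disable"`, so compare its output against the templates before using it.

```python
import json
import plistlib

# Assumption: the expected value is the string "disable".
SETTINGS = {"permissions": {"disableBypassPermissionsMode": "disable"}}

# macOS: XML property list for the com.anthropic.claudecode preference domain.
# Assumption: plist keys mirror the JSON keys as nested dictionaries.
plist_xml = plistlib.dumps(SETTINGS).decode("utf-8")

# Windows: compact separators and no indent keep the REG_SZ value on one line.
registry_value = json.dumps(SETTINGS, separators=(",", ":"))

print(plist_xml)
print(registry_value)  # {"permissions":{"disableBypassPermissionsMode":"disable"}}
```

The script only prints the two renderings; it does not install a profile or write to the registry.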

## Tips

- Replace the placeholder `PayloadUUID` and `PayloadOrganization` values in the `.mobileconfig` with your own (run `uuidgen` to generate a UUID).
- Before deploying to your fleet, test on a single machine and confirm that `/status` lists the source under **Setting sources**, e.g. `Enterprise managed settings (plist)` on macOS or `Enterprise managed settings (HKLM)` on Windows.
- Settings deployed this way sit at the top of the precedence order, so users cannot override them.
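
The placeholder replacement from the first tip can also be scripted. This is a minimal sketch, assuming an unsigned XML profile whose top-level `PayloadContent` is an array of payload dictionaries. The `personalize_profile` helper, the sample profile, and the organization name are hypothetical, and `uuid.uuid4()` stands in for `uuidgen`.

```python
import plistlib
import uuid


def personalize_profile(data: bytes, organization: str) -> bytes:
    """Hypothetical helper: give each payload a fresh UUID and set the organization."""
    profile = plistlib.loads(data)
    # Assumption: PayloadContent is an array of payload dictionaries.
    payloads = [profile, *profile.get("PayloadContent", [])]
    for payload in payloads:
        # Only overwrite keys that the template already contains.
        if "PayloadUUID" in payload:
            payload["PayloadUUID"] = str(uuid.uuid4()).upper()
        if "PayloadOrganization" in payload:
            payload["PayloadOrganization"] = organization
    return plistlib.dumps(profile)


# Hypothetical stand-in for the bytes of the .mobileconfig file.
sample = plistlib.dumps({
    "PayloadUUID": "PLACEHOLDER",
    "PayloadOrganization": "PLACEHOLDER",
    "PayloadContent": [{"PayloadUUID": "PLACEHOLDER"}],
})

updated = personalize_profile(sample, "Example Corp")
print(updated.decode("utf-8"))
```

Each run generates new UUIDs, so save the result rather than regenerating it on every deploy. Round-tripping through `plistlib` also drops any XML comments in the original file.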

## Full Documentation

See the [settings documentation](https://code.claude.com/docs/en/settings#settings-files) for complete documentation on managed settings and settings precedence.
